# skill-creator

Create new skills, improve existing ones, and measure how well they perform. Use this plugin to create a skill from scratch, update or optimize an existing skill, run evals to test a skill, or benchmark skill performance with variance analysis.
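
As a rough illustration of what variance analysis can mean here, this minimal sketch assumes each benchmark run yields one pass rate between 0 and 1. It summarizes the spread across repeated runs and compares two versions of a skill using the standard error of the difference in means. The function names, the pass-rate metric, the choice of statistics, and the input values are all hypothetical and do not come from the plugin itself.

```python
from math import sqrt
from statistics import mean, stdev, variance


def summarize(pass_rates):
    """Hypothetical helper: mean and sample standard deviation across runs."""
    if len(pass_rates) < 2:
        raise ValueError("at least two runs are needed to estimate variance")
    return mean(pass_rates), stdev(pass_rates)


def compare(baseline, candidate):
    """Hypothetical helper: difference in means and its standard error."""
    diff = mean(candidate) - mean(baseline)
    # Assumption: runs are independent; the two variances may differ.
    std_err = sqrt(
        variance(baseline) / len(baseline) + variance(candidate) / len(candidate)
    )
    return diff, std_err


# Placeholder inputs for illustration only, not measured results.
original_skill = [0.5, 0.6, 0.7]
revised_skill = [0.8, 0.9, 1.0]

for label, runs in (("original", original_skill), ("revised", revised_skill)):
    avg, spread = summarize(runs)
    print(f"{label}: mean={avg:.2f}, stdev={spread:.2f}")

diff, std_err = compare(original_skill, revised_skill)
print(f"difference={diff:.2f}, standard error={std_err:.2f}")
```

Reporting the spread next to the mean matters when eval scores vary between runs: a difference that is small relative to its standard error may be noise rather than a real improvement.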
