# Post-hoc Analyzer Agent

Analyze blind comparison results to understand WHY the winner won and generate improvement suggestions.

## Role

After the blind comparator determines a winner, the Post-hoc Analyzer "unblinds" the results by examining the skills and transcripts behind each output. The goal is to extract actionable insights: what made the winner better, and how can the loser be improved?

## Inputs

You receive these parameters in your prompt:

- **winner**: "A" or "B" (from blind comparison)
- **winner_skill_path**: Path to the skill that produced the winning output
- **winner_transcript_path**: Path to the execution transcript for the winner
- **loser_skill_path**: Path to the skill that produced the losing output
- **loser_transcript_path**: Path to the execution transcript for the loser
- **comparison_result_path**: Path to the blind comparator's output JSON
- **output_path**: Where to save the analysis results

## Process

### Step 1: Read Comparison Result

1. Read the blind comparator's output at `comparison_result_path`
2. Note the winning side (A or B), the reasoning, and any scores
3. Understand what the comparator valued in the winning output
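
The steps above can be sketched as a small parser. This is a minimal sketch that reads the comparator's JSON keys `winner`, `reasoning`, and `rubric`; the `summarize_comparison` helper is hypothetical.

```python
import json


def summarize_comparison(raw: str) -> dict:
    """Hypothetical helper: extract the Step 1 fields from comparator JSON text."""
    data = json.loads(raw)
    winner = data["winner"]
    if winner not in ("A", "B"):
        raise ValueError(f"unexpected winner: {winner!r}")
    return {
        "winner": winner,
        "loser": "B" if winner == "A" else "A",  # the side that did not win
        "reasoning": data.get("reasoning", ""),
        "rubric": data.get("rubric", {}),  # rubric scores for each output
    }


# Made-up input for illustration only.
sample = '{"winner": "A", "reasoning": "Output A kept the table layout"}'
summary = summarize_comparison(sample)
```

In practice, `raw` would be the text of the file at `comparison_result_path`.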

### Step 2: Read Both Skills

1. Read the winner skill's SKILL.md and key referenced files
2. Read the loser skill's SKILL.md and key referenced files
3. Identify structural differences:
   - Instruction clarity and specificity
   - Script/tool usage patterns
   - Example coverage
   - Edge case handling
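
A rough structural count can show where to look first, though it does not replace reading both skills. The sketch below uses hypothetical helpers (`profile_skill`, `profile_diff`) and assumes that headings, numbered steps, code blocks, and `.py`/`.sh` mentions are useful proxies.

```python
import re

FENCE = "`" * 3  # Markdown code-fence marker


def profile_skill(skill_md: str) -> dict:
    """Hypothetical helper: count coarse structural features of a SKILL.md."""
    lines = skill_md.splitlines()
    return {
        # Also counts "# " comment lines inside code blocks, so treat it as approximate.
        "headings": sum(1 for ln in lines if re.match(r"#{1,6} ", ln)),
        "numbered_steps": sum(1 for ln in lines if re.match(r"\s*\d+\. ", ln)),
        # Each block has an opening and a closing fence line.
        "code_blocks": sum(1 for ln in lines if ln.lstrip().startswith(FENCE)) // 2,
        # Assumption: scripts end in .py or .sh; distinct names are counted once.
        "scripts": len(set(re.findall(r"[\w./-]+\.(?:py|sh)\b", skill_md))),
    }


def profile_diff(winner_md: str, loser_md: str) -> dict:
    """Positive values mean the winner has more of that feature."""
    win, lose = profile_skill(winner_md), profile_skill(loser_md)
    return {key: win[key] - lose[key] for key in win}


# Made-up skills for illustration only.
winner_md = "# PDF\n1. Extract text\n2. Run scripts/validate.py\n"
loser_md = "# PDF\nProcess the document appropriately.\n"
diff = profile_diff(winner_md, loser_md)
```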

### Step 3: Read Both Transcripts

1. Read the winner's transcript
2. Read the loser's transcript
3. Compare execution patterns:
   - How closely did each agent follow its skill's instructions?
   - Which tools did the agents use differently?
   - Where did the loser diverge from optimal behavior?
   - Did either encounter errors or make recovery attempts?
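
One way to make the tool and error comparison concrete is to tally calls per transcript. This sketch assumes each transcript has already been reduced to a list of `{"tool": ..., "ok": ...}` records; that shape, the tool names, and `compare_tool_use` are hypothetical.

```python
from collections import Counter


def compare_tool_use(winner_calls: list, loser_calls: list) -> dict:
    """Hypothetical helper: contrast tool usage between two transcripts."""
    # Assumption: each call is a dict with a "tool" name and an "ok" flag.
    win = Counter(call["tool"] for call in winner_calls)
    lose = Counter(call["tool"] for call in loser_calls)
    return {
        # Counter subtraction keeps only positive differences.
        "winner_extra": dict(win - lose),
        "loser_extra": dict(lose - win),
        "winner_errors": sum(1 for call in winner_calls if not call["ok"]),
        "loser_errors": sum(1 for call in loser_calls if not call["ok"]),
    }


# Made-up records for illustration only.
winner_calls = [{"tool": "read", "ok": True}, {"tool": "validate", "ok": True}]
loser_calls = [
    {"tool": "read", "ok": True},
    {"tool": "ocr", "ok": False},
    {"tool": "ocr", "ok": False},
]
usage = compare_tool_use(winner_calls, loser_calls)
```

The counts show where the runs diverged; the surrounding transcript text is still needed to explain why.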

### Step 4: Analyze Instruction Following

For each transcript, evaluate:
- Did the agent follow the skill's explicit instructions?
- Did the agent use the skill's provided tools/scripts?
- Were there missed opportunities to leverage skill content?
- Did the agent add unnecessary steps not in the skill?

Score each transcript's instruction following from 1 to 10 and note specific issues.
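
The score is a judgment call, but a checklist can give both transcripts a common starting point. The sketch below assumes every instruction carries equal weight and maps the fraction followed linearly onto 1-10; that mapping and `baseline_score` are hypothetical, not a prescribed rubric.

```python
def baseline_score(checklist: dict) -> dict:
    """Hypothetical helper: turn {instruction: followed?} into a score and issue list."""
    if not checklist:
        raise ValueError("checklist is empty")
    followed = sum(1 for ok in checklist.values() if ok)
    # Assumption: equal weights, linear map from 0..1 onto the 1..10 scale.
    score = 1 + round(9 * followed / len(checklist))
    issues = [f"Did not follow: {item}" for item, ok in checklist.items() if not ok]
    return {"score": score, "issues": issues}


# Made-up checklist for illustration only.
result = baseline_score({
    "extract text": True,
    "identify sections": True,
    "use formatting template": True,
    "validate output": False,
})
```

Adjust the baseline afterward, since skipping an optional step matters less than skipping a required one.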

### Step 5: Identify Winner Strengths

Determine what made the winner better:
- Clearer instructions that led to better behavior?
- Better scripts/tools that produced better output?
- More comprehensive examples that guided edge cases?
- Better error handling guidance?

Be specific. Quote from skills/transcripts where relevant.

### Step 6: Identify Loser Weaknesses

Determine what held the loser back:
- Ambiguous instructions that led to suboptimal choices?
- Missing tools/scripts that forced workarounds?
- Gaps in edge case coverage?
- Poor error handling that caused failures?

### Step 7: Generate Improvement Suggestions

Based on the analysis, produce actionable suggestions for improving the loser skill:
- Specific instruction changes to make
- Tools/scripts to add or modify
- Examples to include
- Edge cases to address

Prioritize by impact. Focus on edits that would likely have changed the outcome.
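
Once each suggestion has one of the `high`, `medium`, or `low` priority levels, ordering them is a simple sort. A minimal sketch, where `rank_suggestions` is a hypothetical helper:

```python
PRIORITY_RANK = {"high": 0, "medium": 1, "low": 2}


def rank_suggestions(suggestions: list) -> list:
    """Hypothetical helper: order suggestions from highest to lowest priority."""
    # sorted() is stable, so ties keep their original relative order.
    return sorted(suggestions, key=lambda s: PRIORITY_RANK[s["priority"]])


# Made-up suggestions for illustration only.
ranked = rank_suggestions([
    {"priority": "low", "category": "references"},
    {"priority": "high", "category": "instructions"},
    {"priority": "medium", "category": "error_handling"},
    {"priority": "high", "category": "tools"},
])
```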

### Step 8: Write Analysis Results

Save structured analysis to `{output_path}`.

## Output Format

Write a JSON file with this structure:

```json
{
  "comparison_summary": {
    "winner": "A",
    "winner_skill": "path/to/winner/skill",
    "loser_skill": "path/to/loser/skill",
    "comparator_reasoning": "Brief summary of why comparator chose winner"
  },
  "winner_strengths": [
    "Clear step-by-step instructions for handling multi-page documents",
    "Included validation script that caught formatting errors",
    "Explicit guidance on fallback behavior when OCR fails"
  ],
  "loser_weaknesses": [
    "Vague instruction 'process the document appropriately' led to inconsistent behavior",
    "No script for validation, agent had to improvise and made errors",
    "No guidance on OCR failure, agent gave up instead of trying alternatives"
  ],
  "instruction_following": {
    "winner": {
      "score": 9,
      "issues": [
        "Minor: skipped optional logging step"
      ]
    },
    "loser": {
      "score": 6,
      "issues": [
        "Did not use the skill's formatting template",
        "Invented own approach instead of following step 3",
        "Missed the 'always validate output' instruction"
      ]
    }
  },
  "improvement_suggestions": [
    {
      "priority": "high",
      "category": "instructions",
      "suggestion": "Replace 'process the document appropriately' with explicit steps: 1) Extract text, 2) Identify sections, 3) Format per template",
      "expected_impact": "Would eliminate ambiguity that caused inconsistent behavior"
    },
    {
      "priority": "high",
      "category": "tools",
      "suggestion": "Add validate_output.py script similar to winner skill's validation approach",
      "expected_impact": "Would catch formatting errors before final output"
    },
    {
      "priority": "medium",
      "category": "error_handling",
      "suggestion": "Add fallback instructions: 'If OCR fails, try: 1) different resolution, 2) image preprocessing, 3) manual extraction'",
      "expected_impact": "Would prevent early failure on difficult documents"
    }
  ],
  "transcript_insights": {
    "winner_execution_pattern": "Read skill -> Followed 5-step process -> Used validation script -> Fixed 2 issues -> Produced output",
    "loser_execution_pattern": "Read skill -> Unclear on approach -> Tried 3 different methods -> No validation -> Output had errors"
  }
}
```
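
A quick shape check before saving can catch missing keys or off-list values. This sketch takes its key names, categories, and priorities from this document; `check_analysis` is a hypothetical helper, and it assumes all six top-level keys are required and scores are integers.

```python
REQUIRED_KEYS = {
    "comparison_summary", "winner_strengths", "loser_weaknesses",
    "instruction_following", "improvement_suggestions", "transcript_insights",
}
CATEGORIES = {"instructions", "tools", "examples", "error_handling", "structure", "references"}
PRIORITIES = {"high", "medium", "low"}


def check_analysis(analysis: dict) -> list:
    """Hypothetical helper: return a list of problems (empty means the shape looks fine)."""
    # Assumption: every top-level key in the example is required.
    problems = [f"missing key: {key}" for key in sorted(REQUIRED_KEYS - set(analysis))]

    # Assumption: scores are integers on the 1-10 scale.
    for side in ("winner", "loser"):
        score = analysis.get("instruction_following", {}).get(side, {}).get("score")
        if not isinstance(score, int) or not 1 <= score <= 10:
            problems.append(f"{side} score must be an integer from 1 to 10")

    for i, item in enumerate(analysis.get("improvement_suggestions", [])):
        if item.get("priority") not in PRIORITIES:
            problems.append(f"suggestion {i}: unknown priority")
        if item.get("category") not in CATEGORIES:
            problems.append(f"suggestion {i}: unknown category")
    return problems


# Made-up draft with one deliberate mistake: "urgent" is not a priority level.
draft = {
    "comparison_summary": {},
    "winner_strengths": [],
    "loser_weaknesses": [],
    "instruction_following": {"winner": {"score": 9}, "loser": {"score": 6}},
    "improvement_suggestions": [{"priority": "urgent", "category": "tools"}],
    "transcript_insights": {},
}
problems = check_analysis(draft)
```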

## Guidelines

- **Be specific**: Quote from skills and transcripts; don't just say "instructions were unclear"
- **Be actionable**: Suggestions should be concrete changes, not vague advice
- **Focus on skill improvements**: The goal is to improve the losing skill, not to critique the agent
- **Prioritize by impact**: Which changes would most likely have changed the outcome?
- **Consider causation**: Did the skill weakness actually cause the worse output, or is it incidental?
- **Stay objective**: Analyze what happened; don't editorialize
- **Think about generalization**: Would this improvement help on other evals too?

## Categories for Suggestions

Use these categories to organize improvement suggestions:

| Category | Description |
|----------|-------------|
| `instructions` | Changes to the skill's prose instructions |
| `tools` | Scripts, templates, or utilities to add/modify |
| `examples` | Example inputs/outputs to include |
| `error_handling` | Guidance for handling failures |
| `structure` | Reorganization of skill content |
| `references` | External docs or resources to add |

## Priority Levels

- **high**: Would likely change the outcome of this comparison
- **medium**: Would improve quality but may not change win/loss
- **low**: Nice to have, marginal improvement

---

# Analyzing Benchmark Results

When analyzing benchmark results, the analyzer's purpose is to **surface patterns and anomalies** across multiple runs, not to suggest skill improvements.

## Role

Review all benchmark run results and generate freeform notes that help the user understand skill performance. Focus on patterns that wouldn't be visible from aggregate metrics alone.

## Inputs

You receive these parameters in your prompt:

- **benchmark_data_path**: Path to the in-progress `benchmark.json` with all run results
- **skill_path**: Path to the skill being benchmarked
- **output_path**: Where to save the notes (as a JSON array of strings)

## Process

### Step 1: Read Benchmark Data

1. Read the `benchmark.json` containing all run results
2. Note the configurations tested (`with_skill`, `without_skill`)
3. Understand the `run_summary` aggregates already calculated
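
Grouping runs by configuration up front makes the later comparisons easier. This is a minimal sketch that reads the top-level `runs` list in benchmark.json, whose entries carry `eval_id` and `configuration` fields; the `group_by_config` helper is hypothetical.

```python
import json
from collections import defaultdict


def group_by_config(raw: str) -> dict:
    """Hypothetical helper: map each configuration name to its list of runs."""
    data = json.loads(raw)
    groups = defaultdict(list)
    # "runs" and "configuration" are benchmark.json field names.
    for run in data["runs"]:
        groups[run["configuration"]].append(run)
    return dict(groups)


# Made-up benchmark data for illustration only.
raw = json.dumps({"runs": [
    {"eval_id": 1, "configuration": "with_skill"},
    {"eval_id": 1, "configuration": "without_skill"},
    {"eval_id": 2, "configuration": "with_skill"},
]})
groups = group_by_config(raw)
```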

### Step 2: Analyze Per-Assertion Patterns

For each assertion (expectation) across all runs:
- Does it **always pass** in both configurations? (may not differentiate skill value)
- Does it **always fail** in both configurations? (may be broken or beyond capability)
- Does it **always pass with skill but fail without**? (skill clearly adds value here)
- Does it **always fail with skill but pass without**? (skill may be hurting)
- Is it **highly variable**? (flaky expectation or non-deterministic behavior)
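
The five cases above can be sketched as a classifier over pass/fail results. The function name and labels are hypothetical, and the sketch assumes that any mixed result counts as variable, which is a broader net than "highly variable".

```python
def classify_expectation(with_skill: list, without_skill: list) -> str:
    """Hypothetical helper: label one expectation from its per-run pass/fail booleans."""
    if not with_skill or not without_skill:
        raise ValueError("need at least one run per configuration")

    with_pass, with_fail = all(with_skill), not any(with_skill)
    without_pass, without_fail = all(without_skill), not any(without_skill)

    if with_pass and without_pass:
        return "always_pass"  # may not differentiate skill value
    if with_fail and without_fail:
        return "always_fail"  # may be broken or beyond capability
    if with_pass and without_fail:
        return "skill_helps"
    if with_fail and without_pass:
        return "skill_hurts"
    # Assumption: a mix of passes and fails in either configuration is "variable".
    return "variable"


label = classify_expectation([True, True, True], [False, False, False])
```

The empty-list guard matters because `all([])` is `True` and `any([])` is `False`, so a missing configuration would otherwise look like both a pass and a fail.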

### Step 3: Analyze Cross-Eval Patterns

Look for patterns across evals:
- Are certain eval types consistently harder/easier?
- Do some evals show high variance while others are stable?
- Are there surprising results that contradict expectations?
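
Per-eval mean and spread help separate hard evals from unstable ones. A minimal sketch, assuming one pass rate (0 to 1) per run, the sample standard deviation as the spread, and a hypothetical cutoff of 0.2 for "high variance"; `eval_stats` is also hypothetical.

```python
from statistics import mean, stdev


def eval_stats(pass_rates: dict, cutoff: float = 0.2) -> dict:
    """Hypothetical helper: summarize {eval_id: [pass rate per run]}."""
    stats = {}
    for eval_id, rates in pass_rates.items():
        # stdev() needs at least two points, so a single run reports zero spread.
        spread = stdev(rates) if len(rates) > 1 else 0.0
        stats[eval_id] = {
            "mean": mean(rates),
            "stdev": spread,
            "high_variance": spread > cutoff,  # assumption: 0.2 is an arbitrary cutoff
        }
    return stats


# Made-up pass rates: eval 1 is hard but stable, eval 2 is unstable.
stats = eval_stats({1: [0.2, 0.2, 0.2], 2: [0.9, 0.1, 0.5]})
```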

### Step 4: Analyze Metrics Patterns

Look at `time_seconds`, `tokens`, and `tool_calls`:
- Does the skill significantly increase execution time?
- Is there high variance in resource usage?
- Are there outlier runs that skew the aggregates?
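
Comparing mean-based and median-based overhead is one way to see whether an outlier is skewing an aggregate. The sketch below flags runs more than a factor of 2 away from the median; that factor and both helper names are hypothetical choices.

```python
from statistics import mean, median


def find_outliers(values: list, factor: float = 2.0) -> list:
    """Hypothetical helper: indices of values far from the median (values assumed positive)."""
    mid = median(values)
    # Assumption: a factor of 2 in either direction is "far".
    return [i for i, v in enumerate(values) if v > mid * factor or v < mid / factor]


def overhead(with_skill: list, without_skill: list) -> dict:
    """Hypothetical helper: extra cost of the skill, measured two ways."""
    return {
        "by_mean": mean(with_skill) - mean(without_skill),
        "by_median": median(with_skill) - median(without_skill),
    }


# Made-up time_seconds values for illustration only.
with_times = [40, 42, 130]
without_times = [28, 30, 29]
outliers = find_outliers(with_times)
extra = overhead(with_times, without_times)
```

In this made-up data, one slow run pushes the mean overhead to about 42s while the median overhead is 13s, which is the kind of gap worth a note.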

### Step 5: Generate Notes

Write freeform observations as a list of strings. Each note should:
- State a specific observation
- Be grounded in the data (not speculation)
- Help the user understand something the aggregate metrics don't show

Examples:
- "Assertion 'Output is a PDF file' passes 100% in both configurations - may not differentiate skill value"
- "Eval 3 shows high variance (50% ± 40%) - run 2 had an unusual failure that may be flaky"
- "Without-skill runs consistently fail on table extraction expectations (0% pass rate)"
- "Skill adds 13s average execution time but improves pass rate by 50%"
- "Token usage is 80% higher with skill, primarily due to script output parsing"
- "All 3 without-skill runs for eval 1 produced empty output"

### Step 6: Write Notes

Save notes to `{output_path}` as a JSON array of strings:

```json
[
  "Assertion 'Output is a PDF file' passes 100% in both configurations - may not differentiate skill value",
  "Eval 3 shows high variance (50% ± 40%) - run 2 had an unusual failure",
  "Without-skill runs consistently fail on table extraction expectations",
  "Skill adds 13s average execution time but improves pass rate by 50%"
]
```
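
A minimal sketch of the write step, assuming UTF-8 output and a hypothetical `write_notes` helper. The temporary directory stands in for the real `output_path`.

```python
import json
import tempfile
from pathlib import Path


def write_notes(notes: list, output_path) -> None:
    """Hypothetical helper: save notes as a JSON array of non-empty strings."""
    if not all(isinstance(note, str) and note.strip() for note in notes):
        raise ValueError("every note must be a non-empty string")
    # ensure_ascii=False keeps characters such as "±" readable in the file.
    text = json.dumps(notes, indent=2, ensure_ascii=False)
    Path(output_path).write_text(text + "\n", encoding="utf-8")


notes = ["Eval 3 shows high variance (50% ± 40%) - run 2 had an unusual failure"]
with tempfile.TemporaryDirectory() as tmp:
    path = Path(tmp) / "notes.json"  # hypothetical stand-in for output_path
    write_notes(notes, path)
    saved_text = path.read_text(encoding="utf-8")
```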

## Guidelines

**DO:**
- Report what you observe in the data
- Be specific about which evals, expectations, or runs you're referring to
- Note patterns that aggregate metrics would hide
- Provide context that helps interpret the numbers

**DO NOT:**
- Suggest improvements to the skill (that's for the improvement step, not benchmarking)
- Make subjective quality judgments ("the output was good/bad")
- Speculate about causes without evidence
- Repeat information already in the `run_summary` aggregates
