# JSON Schemas

This document defines the JSON schemas used by skill-creator, each illustrated with an example file.

---

## evals.json

Defines the evals for a skill. Located at `evals/evals.json` within the skill directory.

```json
{
  "skill_name": "example-skill",
  "evals": [
    {
      "id": 1,
      "prompt": "User's example prompt",
      "expected_output": "Description of expected result",
      "files": ["evals/files/sample1.pdf"],
      "expectations": [
        "The output includes X",
        "The skill used script Y"
      ]
    }
  ]
}
```

**Fields:**
- `skill_name`: Must match the name in the skill's frontmatter
- `evals[].id`: Unique integer identifier
- `evals[].prompt`: The task to execute
- `evals[].expected_output`: Human-readable description of success
- `evals[].files`: Optional list of input file paths (relative to skill root)
- `evals[].expectations`: List of verifiable statements
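
The field rules above can be checked before a run. This is a minimal sketch; `validate_evals` is a hypothetical helper, not part of skill-creator.

```python
from pathlib import PurePosixPath


def validate_evals(doc: dict) -> list:
    """Hypothetical helper: list the problems in a parsed evals.json."""
    problems = []
    if not isinstance(doc.get("skill_name"), str):
        problems.append("skill_name must be a string")

    seen_ids = set()
    for index, item in enumerate(doc.get("evals", [])):
        eval_id = item.get("id")
        # Compare the exact type because bool is a subclass of int.
        if type(eval_id) is not int:
            problems.append(f"evals[{index}].id must be an integer")
        elif eval_id in seen_ids:
            problems.append(f"evals[{index}].id {eval_id} is duplicated")
        else:
            seen_ids.add(eval_id)

        # Paths are relative to the skill root, so reject absolute ones.
        for path in item.get("files", []):
            if PurePosixPath(path).is_absolute():
                problems.append(f"evals[{index}].files has absolute path {path}")
    return problems
```

Returning a list instead of raising on the first error lets one pass report every problem in the file.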

---

## history.json

Tracks version progression in Improve mode. Located at workspace root.

```json
{
  "started_at": "2026-01-15T10:30:00Z",
  "skill_name": "pdf",
  "current_best": "v2",
  "iterations": [
    {
      "version": "v0",
      "parent": null,
      "expectation_pass_rate": 0.65,
      "grading_result": "baseline",
      "is_current_best": false
    },
    {
      "version": "v1",
      "parent": "v0",
      "expectation_pass_rate": 0.75,
      "grading_result": "won",
      "is_current_best": false
    },
    {
      "version": "v2",
      "parent": "v1",
      "expectation_pass_rate": 0.85,
      "grading_result": "won",
      "is_current_best": true
    }
  ]
}
```

**Fields:**
- `started_at`: ISO 8601 timestamp of when improvement started
- `skill_name`: Name of the skill being improved
- `current_best`: Version identifier of the best performer
- `iterations[].version`: Version identifier (v0, v1, ...)
- `iterations[].parent`: Version this one was derived from (`null` for the baseline)
- `iterations[].expectation_pass_rate`: Fraction of expectations passed in grading (0 to 1)
- `iterations[].grading_result`: One of `"baseline"`, `"won"`, `"lost"`, or `"tie"`
- `iterations[].is_current_best`: Whether this is the current best version
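
`current_best` and the per-iteration `is_current_best` flags record the same fact, so they need to change together. The sketch below assumes that a `"baseline"` or `"won"` result promotes the new version and that versions are numbered sequentially; `record_iteration` is a hypothetical name.

```python
VALID_RESULTS = {"baseline", "won", "lost", "tie"}


def record_iteration(history: dict, parent, pass_rate: float, result: str) -> str:
    """Hypothetical helper: append an iteration and return its version id."""
    if result not in VALID_RESULTS:
        raise ValueError(f"unknown grading_result: {result}")

    iterations = history["iterations"]
    # Assumption: versions are numbered v0, v1, ... in insertion order.
    version = f"v{len(iterations)}"
    # Assumption: only a baseline or a win becomes the current best.
    promote = result in ("baseline", "won")

    if promote:
        # Clear the old flags so exactly one iteration is marked best.
        for iteration in iterations:
            iteration["is_current_best"] = False
        history["current_best"] = version

    iterations.append({
        "version": version,
        "parent": parent,
        "expectation_pass_rate": pass_rate,
        "grading_result": result,
        "is_current_best": promote,
    })
    return version
```

Under this rule, an iteration keeps `"won"` as its result after a later version replaces it as the best, as `v1` does in the example.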

---

## grading.json

Output from the grader agent. Located at `<run-dir>/grading.json`.

```json
{
  "expectations": [
    {
      "text": "The output includes the name 'John Smith'",
      "passed": true,
      "evidence": "Found in transcript Step 3: 'Extracted names: John Smith, Sarah Johnson'"
    },
    {
      "text": "The spreadsheet has a SUM formula in cell B10",
      "passed": false,
      "evidence": "No spreadsheet was created. The output was a text file."
    }
  ],
  "summary": {
    "passed": 2,
    "failed": 1,
    "total": 3,
    "pass_rate": 0.67
  },
  "execution_metrics": {
    "tool_calls": {
      "Read": 5,
      "Write": 2,
      "Bash": 8
    },
    "total_tool_calls": 15,
    "total_steps": 6,
    "errors_encountered": 0,
    "output_chars": 12450,
    "transcript_chars": 3200
  },
  "timing": {
    "executor_duration_seconds": 165.0,
    "grader_duration_seconds": 26.0,
    "total_duration_seconds": 191.0
  },
  "claims": [
    {
      "claim": "The form has 12 fillable fields",
      "type": "factual",
      "verified": true,
      "evidence": "Counted 12 fields in field_info.json"
    }
  ],
  "user_notes_summary": {
    "uncertainties": ["Used 2023 data, may be stale"],
    "needs_review": [],
    "workarounds": ["Fell back to text overlay for non-fillable fields"]
  },
  "eval_feedback": {
    "suggestions": [
      {
        "assertion": "The output includes the name 'John Smith'",
        "reason": "A hallucinated document that mentions the name would also pass"
      }
    ],
    "overall": "Assertions check presence but not correctness."
  }
}
```

**Fields:**
- `expectations[]`: Graded expectations, each with `text`, `passed`, and `evidence`
- `summary`: Aggregate pass/fail counts and pass rate
- `execution_metrics`: Tool usage and output size (from executor's metrics.json)
- `timing`: Wall clock timing (from timing.json)
- `claims`: Claims extracted from the output, each with its verification result and evidence
- `user_notes_summary`: Issues flagged by the executor
- `eval_feedback`: (optional) Improvement suggestions for the evals, only present when the grader identifies issues worth raising
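
Deriving `summary` from `expectations[]` keeps the counts and the list in agreement. This is a minimal sketch; the `summarize` name, the two-decimal rounding, and the `0.0` rate for an empty list are assumptions.

```python
def summarize(expectations: list) -> dict:
    """Hypothetical helper: build the `summary` object from graded expectations."""
    total = len(expectations)
    passed = sum(1 for item in expectations if item["passed"])
    return {
        "passed": passed,
        "failed": total - passed,
        "total": total,
        # Assumptions: round to two decimals, report 0.0 when nothing was graded.
        "pass_rate": round(passed / total, 2) if total else 0.0,
    }


print(summarize([{"passed": True}, {"passed": True}, {"passed": False}]))
# {'passed': 2, 'failed': 1, 'total': 3, 'pass_rate': 0.67}
```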

---

## metrics.json

Output from the executor agent. Located at `<run-dir>/outputs/metrics.json`.

```json
{
  "tool_calls": {
    "Read": 5,
    "Write": 2,
    "Bash": 8,
    "Edit": 1,
    "Glob": 2,
    "Grep": 0
  },
  "total_tool_calls": 18,
  "total_steps": 6,
  "files_created": ["filled_form.pdf", "field_values.json"],
  "errors_encountered": 0,
  "output_chars": 12450,
  "transcript_chars": 3200
}
```

**Fields:**
- `tool_calls`: Count per tool type
- `total_tool_calls`: Sum of all tool calls
- `total_steps`: Number of major execution steps
- `files_created`: List of output files created
- `errors_encountered`: Number of errors during execution
- `output_chars`: Total character count of output files
- `transcript_chars`: Character count of transcript
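
Most of these fields can be derived from raw run data. The following sketch assumes the executor keeps a list of tool names (one per call) and the text of each output file; `build_metrics` and its parameters are hypothetical.

```python
from collections import Counter


def build_metrics(tool_log: list, outputs: dict, transcript: str,
                  total_steps: int, errors: int) -> dict:
    """Hypothetical helper: assemble a metrics.json object.

    Assumed inputs: `tool_log` holds one tool name per call, and
    `outputs` maps each output file name to its text content.
    """
    counts = Counter(tool_log)
    return {
        "tool_calls": dict(counts),
        # Summing the per-tool counts keeps the total consistent with them.
        "total_tool_calls": sum(counts.values()),
        "total_steps": total_steps,
        "files_created": list(outputs),
        "errors_encountered": errors,
        "output_chars": sum(len(text) for text in outputs.values()),
        "transcript_chars": len(transcript),
    }
```

Tools that were never called are omitted here rather than listed with a count of `0`, and binary outputs such as PDFs would need their own counting rule.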

---

## timing.json

Wall clock timing for a run. Located at `<run-dir>/timing.json`.

**How to capture:** When a subagent task completes, the task notification includes `total_tokens` and `duration_ms`. Save both values immediately: they are not persisted anywhere else and cannot be recovered later.

```json
{
  "total_tokens": 84852,
  "duration_ms": 23332,
  "total_duration_seconds": 23.3,
  "executor_start": "2026-01-15T10:30:00Z",
  "executor_end": "2026-01-15T10:32:45Z",
  "executor_duration_seconds": 165.0,
  "grader_start": "2026-01-15T10:32:46Z",
  "grader_end": "2026-01-15T10:33:12Z",
  "grader_duration_seconds": 26.0
}
```
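
The duration fields can be derived from the other values. The sketch below infers the rules from the example: each phase duration is its end minus its start, and `total_duration_seconds` appears to be `duration_ms` converted to seconds. Both helper names are hypothetical.

```python
from datetime import datetime


def seconds_between(start: str, end: str) -> float:
    """Hypothetical helper: seconds between two ISO 8601 timestamps."""
    def parse(value: str) -> datetime:
        # Python versions before 3.11 do not accept a trailing "Z" here.
        return datetime.fromisoformat(value.replace("Z", "+00:00"))

    return (parse(end) - parse(start)).total_seconds()


def ms_to_seconds(duration_ms: int) -> float:
    """Hypothetical helper; one-decimal rounding is inferred from the example."""
    return round(duration_ms / 1000, 1)


print(seconds_between("2026-01-15T10:30:00Z", "2026-01-15T10:32:45Z"))  # 165.0
print(seconds_between("2026-01-15T10:32:46Z", "2026-01-15T10:33:12Z"))  # 26.0
print(ms_to_seconds(23332))  # 23.3
```

The `grading.json` example uses the same field name differently: its `total_duration_seconds` (191.0) equals the executor and grader durations added together.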

---

## benchmark.json

Output from Benchmark mode. Located at `benchmarks/<timestamp>/benchmark.json`.

```json
{
  "metadata": {
    "skill_name": "pdf",
    "skill_path": "/path/to/pdf",
    "executor_model": "claude-sonnet-4-20250514",
    "analyzer_model": "most-capable-model",
    "timestamp": "2026-01-15T10:30:00Z",
    "evals_run": [1, 2, 3],
    "runs_per_configuration": 3
  },

  "runs": [
    {
      "eval_id": 1,
      "eval_name": "Ocean",
      "configuration": "with_skill",
      "run_number": 1,
      "result": {
        "pass_rate": 0.85,
        "passed": 6,
        "failed": 1,
        "total": 7,
        "time_seconds": 42.5,
        "tokens": 3800,
        "tool_calls": 18,
        "errors": 0
      },
      "expectations": [
        {"text": "...", "passed": true, "evidence": "..."}
      ],
      "notes": [
        "Used 2023 data, may be stale",
        "Fell back to text overlay for non-fillable fields"
      ]
    }
  ],

  "run_summary": {
    "with_skill": {
      "pass_rate": {"mean": 0.85, "stddev": 0.05, "min": 0.80, "max": 0.90},
      "time_seconds": {"mean": 45.0, "stddev": 12.0, "min": 32.0, "max": 58.0},
      "tokens": {"mean": 3800, "stddev": 400, "min": 3200, "max": 4100}
    },
    "without_skill": {
      "pass_rate": {"mean": 0.35, "stddev": 0.08, "min": 0.28, "max": 0.45},
      "time_seconds": {"mean": 32.0, "stddev": 8.0, "min": 24.0, "max": 42.0},
      "tokens": {"mean": 2100, "stddev": 300, "min": 1800, "max": 2500}
    },
    "delta": {
      "pass_rate": "+0.50",
      "time_seconds": "+13.0",
      "tokens": "+1700"
    }
  },

  "notes": [
    "Assertion 'Output is a PDF file' passes 100% in both configurations - may not differentiate skill value",
    "Eval 3 shows high variance (50% ± 40%) - may be flaky or model-dependent",
    "Without-skill runs consistently fail on table extraction expectations",
    "Skill adds 13s average execution time but improves pass rate by 50%"
  ]
}
```

**Fields:**
- `metadata`: Information about the benchmark run
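  - `skill_name`: Name of the skill
  - `skill_path`: Path to the skill directory
  - `executor_model` / `analyzer_model`: Models used by the executor and the analyzer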
  - `timestamp`: When the benchmark was run
  - `evals_run`: List of eval names or IDs
  - `runs_per_configuration`: Number of runs per config (e.g. 3)
- `runs[]`: Individual run results
  - `eval_id`: Numeric eval identifier
  - `eval_name`: Human-readable eval name (used as section header in the viewer)
  - `configuration`: Must be `"with_skill"` or `"without_skill"` (the viewer uses this exact string for grouping and color coding)
  - `run_number`: Integer run number (1, 2, 3...)
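  - `result`: Nested object with `pass_rate`, `passed`, `failed`, `total`, `time_seconds`, `tokens`, `tool_calls`, `errors`
  - `expectations`: Graded expectations for the run, each with `text`, `passed`, and `evidence`
  - `notes`: Per-run notes, such as uncertainties and workarounds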
- `run_summary`: Statistical aggregates per configuration
  - `with_skill` / `without_skill`: Each contains `pass_rate`, `time_seconds`, and `tokens` objects with `mean`, `stddev`, `min`, and `max` fields
  - `delta`: The `with_skill` mean minus the `without_skill` mean, as signed strings like `"+0.50"`, `"+13.0"`, `"+1700"`
- `notes`: Freeform observations from the analyzer
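
One way to compute `run_summary` from `runs[]` is sketched below. It assumes `stddev` is the sample standard deviation, that each configuration has at least one run, and that the delta precision matches the example strings; the function names are hypothetical.

```python
from statistics import mean, stdev

# Assumption: format specs inferred from "+0.50", "+13.0", and "+1700".
DELTA_FORMATS = {"pass_rate": "+.2f", "time_seconds": "+.1f", "tokens": "+.0f"}


def describe(values: list) -> dict:
    """Hypothetical helper: mean, stddev, min, and max of one metric."""
    return {
        "mean": mean(values),
        # Assumption: sample standard deviation, which needs two or more values.
        "stddev": stdev(values) if len(values) > 1 else 0.0,
        "min": min(values),
        "max": max(values),
    }


def build_run_summary(runs: list) -> dict:
    """Hypothetical helper: aggregate runs per configuration, then take deltas."""
    summary = {}
    for config in ("with_skill", "without_skill"):
        results = [run["result"] for run in runs if run["configuration"] == config]
        summary[config] = {
            metric: describe([result[metric] for result in results])
            for metric in DELTA_FORMATS
        }

    # A positive delta means the with-skill mean is higher.
    summary["delta"] = {
        metric: format(
            summary["with_skill"][metric]["mean"]
            - summary["without_skill"][metric]["mean"],
            spec,
        )
        for metric, spec in DELTA_FORMATS.items()
    }
    return summary
```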

**Important:** The viewer reads these field names exactly. Using `config` instead of `configuration`, or putting `pass_rate` at the top level of a run instead of nested under `result`, will cause the viewer to show empty/zero values. Always reference this schema when generating benchmark.json manually.
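
Because these mistakes show up only as empty or zero values, a quick check before opening the viewer can help. This minimal sketch covers just the two pitfalls named above; `check_runs` is a hypothetical helper and does not reproduce the viewer's own logic.

```python
CONFIGURATIONS = {"with_skill", "without_skill"}


def check_runs(benchmark: dict) -> list:
    """Hypothetical helper: flag run entries the viewer may misread."""
    problems = []
    for index, run in enumerate(benchmark.get("runs", [])):
        # Catches both a misnamed key (such as `config`) and an unknown value.
        if run.get("configuration") not in CONFIGURATIONS:
            problems.append(f"runs[{index}]: missing or invalid configuration")
        # `pass_rate` is only read from inside `result`.
        if "pass_rate" not in run.get("result", {}):
            problems.append(f"runs[{index}]: pass_rate must be nested under result")
    return problems
```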

---

## comparison.json

Output from the blind comparator. Located at `<grading-dir>/comparison-N.json`.

```json
{
  "winner": "A",
  "reasoning": "Output A provides a complete solution with proper formatting and all required fields. Output B is missing the date field and has formatting inconsistencies.",
  "rubric": {
    "A": {
      "content": {
        "correctness": 5,
        "completeness": 5,
        "accuracy": 4
      },
      "structure": {
        "organization": 4,
        "formatting": 5,
        "usability": 4
      },
      "content_score": 4.7,
      "structure_score": 4.3,
      "overall_score": 9.0
    },
    "B": {
      "content": {
        "correctness": 3,
        "completeness": 2,
        "accuracy": 3
      },
      "structure": {
        "organization": 3,
        "formatting": 2,
        "usability": 3
      },
      "content_score": 2.7,
      "structure_score": 2.7,
      "overall_score": 5.4
    }
  },
  "output_quality": {
    "A": {
      "score": 9,
      "strengths": ["Complete solution", "Well-formatted", "All fields present"],
      "weaknesses": ["Minor style inconsistency in header"]
    },
    "B": {
      "score": 5,
      "strengths": ["Readable output", "Correct basic structure"],
      "weaknesses": ["Missing date field", "Formatting inconsistencies", "Partial data extraction"]
    }
  },
  "expectation_results": {
    "A": {
      "passed": 4,
      "total": 5,
      "pass_rate": 0.80,
      "details": [
        {"text": "Output includes name", "passed": true}
      ]
    },
    "B": {
      "passed": 3,
      "total": 5,
      "pass_rate": 0.60,
      "details": [
        {"text": "Output includes name", "passed": true}
      ]
    }
  }
}
```
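
The scoring formula is not stated here, but the example numbers fit a simple rule: each group score is the mean of its criteria rounded to one decimal, and `overall_score` is the sum of the two rounded group scores. The sketch below applies that inferred rule; `score_rubric` is a hypothetical name.

```python
from statistics import mean


def score_rubric(entry: dict) -> dict:
    """Hypothetical helper: derive scores for one side (A or B) of the rubric."""
    # Assumption: a group score is the mean of its criteria, to one decimal.
    content = round(mean(entry["content"].values()), 1)
    structure = round(mean(entry["structure"].values()), 1)
    return {
        "content_score": content,
        "structure_score": structure,
        # Assumption: the overall score adds the already rounded group scores.
        "overall_score": round(content + structure, 1),
    }


side_a = {
    "content": {"correctness": 5, "completeness": 5, "accuracy": 4},
    "structure": {"organization": 4, "formatting": 5, "usability": 4},
}
print(score_rubric(side_a))
# {'content_score': 4.7, 'structure_score': 4.3, 'overall_score': 9.0}
```

Output B shows why the rounding order matters: adding the rounded scores gives 5.4, while adding the unrounded means would round to 5.3.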

---

## analysis.json

Output from the post-hoc analyzer. Located at `<grading-dir>/analysis.json`.

```json
{
  "comparison_summary": {
    "winner": "A",
    "winner_skill": "path/to/winner/skill",
    "loser_skill": "path/to/loser/skill",
    "comparator_reasoning": "Brief summary of why comparator chose winner"
  },
  "winner_strengths": [
    "Clear step-by-step instructions for handling multi-page documents",
    "Included validation script that caught formatting errors"
  ],
  "loser_weaknesses": [
    "Vague instruction 'process the document appropriately' led to inconsistent behavior",
    "No script for validation, agent had to improvise"
  ],
  "instruction_following": {
    "winner": {
      "score": 9,
      "issues": ["Minor: skipped optional logging step"]
    },
    "loser": {
      "score": 6,
      "issues": [
        "Did not use the skill's formatting template",
        "Invented own approach instead of following step 3"
      ]
    }
  },
  "improvement_suggestions": [
    {
      "priority": "high",
      "category": "instructions",
      "suggestion": "Replace 'process the document appropriately' with explicit steps",
      "expected_impact": "Would eliminate ambiguity that caused inconsistent behavior"
    }
  ],
  "transcript_insights": {
    "winner_execution_pattern": "Read skill -> Followed 5-step process -> Used validation script",
    "loser_execution_pattern": "Read skill -> Unclear on approach -> Tried 3 different methods"
  }
}
```
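
A consumer of this file might work through `improvement_suggestions` in priority order. This is a minimal sketch: only `"high"` appears in the example, so the `"medium"` and `"low"` levels are assumptions, as is the `ordered_suggestions` name.

```python
# Assumption: "medium" and "low" exist alongside "high".
PRIORITY_RANK = {"high": 0, "medium": 1, "low": 2}


def ordered_suggestions(analysis: dict) -> list:
    """Hypothetical helper: suggestion texts, highest priority first."""
    items = analysis.get("improvement_suggestions", [])
    # Unknown priorities sort last; the stable sort keeps ties in file order.
    ranked = sorted(
        items,
        key=lambda item: PRIORITY_RANK.get(item["priority"], len(PRIORITY_RANK)),
    )
    return [item["suggestion"] for item in ranked]
```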
